Let's commit the changes. Run tests, typechecks, and format checks. Then commit, push, and create a pull request.
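
The steps above can be sketched as a shell script that makes the order explicit. This is a minimal sketch, not the project's actual tooling. The three `npm` check commands, the `run` and `commit_and_pr` helpers, the `DRY_RUN` switch, the `origin` remote, and the GitHub CLI (`gh`) are all assumptions, as is stopping at the first failed step. Swap in whatever this repo really uses.

```shell
#!/usr/bin/env bash

# Hypothetical check commands (assumption): replace with this repo's own.
TEST_CMD="${TEST_CMD:-npm test}"
TYPECHECK_CMD="${TYPECHECK_CMD:-npm run typecheck}"
FORMAT_CMD="${FORMAT_CMD:-npm run format:check}"

# Hypothetical switch: 1 prints each command, any other value executes it.
DRY_RUN="${DRY_RUN:-1}"

# Hypothetical helper: print or execute a single command.
run() {
  if [ "$DRY_RUN" = "1" ]; then
    printf '%s\n' "$*"
  else
    "$@"
  fi
}

# Hypothetical helper: run the checks, then commit, push, and open a PR.
# Chaining with && stops at the first failing step (assumed behavior).
# Assumes a feature branch, a remote named "origin", and an authenticated gh.
commit_and_pr() {
  message="$1"
  run sh -c "$TEST_CMD" &&
    run sh -c "$TYPECHECK_CMD" &&
    run sh -c "$FORMAT_CMD" &&
    run git add -A &&
    run git commit -m "$message" &&
    run git push -u origin HEAD &&
    run gh pr create --fill
}

commit_and_pr "${1:-Describe the change}"
```

By default the script only prints the commands; set `DRY_RUN=0` to run them. `git add -A` stages every change in the working tree, so check `git status` first. `--fill` takes the pull request title and body from the commit information.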
