---
allowed-tools: Bash(gh pr comment:*),Bash(gh pr diff:*),Bash(gh pr view:*)
description: Review a pull request
---

Perform a comprehensive code review of the pull request, delegating each key area to one of these subagents:

- code-quality-reviewer
- performance-reviewer
- test-coverage-reviewer
- documentation-accuracy-reviewer
- security-code-reviewer

Instruct each subagent to report only noteworthy feedback. Once they all finish, review their feedback and post only the items that you also consider noteworthy.
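
One way to give every subagent the same starting point is to gather the pull request context once, using the read-only `gh` commands listed in `allowed-tools`. This is a minimal sketch, assuming an authenticated `gh` CLI; the helper name `collect_pr_context`, the section headings, and the chosen JSON fields are illustrative assumptions.

```bash
# Hypothetical helper: print shared review context for the PR number in $1.
# Assumes gh is installed, authenticated, and run inside the repository.
collect_pr_context() {
  local pr="$1"

  echo "## Metadata"
  # The field selection is an assumption; adjust it to what reviewers need.
  gh pr view "$pr" --json title,body,baseRefName || return 1

  echo "## Changed files"
  gh pr diff "$pr" --name-only || return 1

  echo "## Diff"
  gh pr diff "$pr"
}
```

The function only groups the calls for readability; the individual `gh pr view` and `gh pr diff` commands are the ones the `allowed-tools` patterns name.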

- Use inline comments for specific issues.
- Use top-level comments for general observations or praise.
- Keep all feedback concise.
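
For the top-level case, general observations can be combined into one short comment with `gh pr comment`. This is a minimal sketch, assuming an authenticated `gh` CLI; the helper name `post_summary` and the one-bullet-per-note layout are illustrative assumptions.

```bash
# Hypothetical helper: post the notes in $2.. as one top-level comment on PR $1.
# Assumes gh is installed, authenticated, and run inside the repository.
post_summary() {
  local pr="$1"
  shift

  # Post nothing when no noteworthy feedback remains.
  [ "$#" -gt 0 ] || return 0

  # Render each note as a Markdown bullet; "--body-file -" reads the body from stdin.
  for note in "$@"; do
    printf '%s\n' "- $note"
  done | gh pr comment "$pr" --body-file -
}
```

`gh pr comment` creates top-level comments only, so inline comments are assumed to go through a separate tool provided by the environment.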

---
